# Pull request review crew

A crew of Claude agents reviews each pull request that's ready for review. A bug-hunting agent finds bugs, a verifier proves each one with a failing test that our code runs, a skeptic scores whether it's worth fixing, a patcher fixes it and a reviewer tries to break the fix. The crew leaves one comment, with a risk rating and a fix for each proven bug, and a person decides what merges.

[GUIDE.md](GUIDE.md) walks through every step, with its prompt, its code and what we measured.

## Results

We tested the crew on 98 pull requests with 73 known bugs. On the known bugs, it does about as well as a single Opus session, fixing about 53 to that session's 50, and it costs more: \$1.03 a pull request against \$0.70. The crew pulls ahead on real bugs that weren't on our list, fixing about 117 to the session's 88. Claude models graded that second count.

| Setup | Known bugs fixed, of 73 | Other real faults fixed | Cost per pull request (\$) |
| :- | -: | -: | -: |
| Balanced (default) | 52.7 | 117.3 | 1.03 |
| The plain Fable session | 55.0 | 110.0 | 1.39 |
| The plain Opus session | 50.0 | 88.0 | 0.70 |

These are means over runs on 98 fresh pull requests from public Python projects, 58 of which hold the 73 known bugs. Each project's own later tests judged the known bugs. [GUIDE.md](GUIDE.md) has the full table, with every setup, and explains how we measured.
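
One rough way to read the table is cost per fix. This is a minimal sketch, assuming a known bug and another real fault count the same; the `cost_per_fix` helper and the short setup names are hypothetical, and the numbers are copied from the table.

```bash
# Hypothetical helper. Each input row: setup, known fixed, other fixed, dollars a pull request.
# Prints: setup, total dollars over 98 pull requests, dollars per fix.
# Assumption: both kinds of fix weigh the same.
cost_per_fix() {
  LC_ALL=C awk -v prs=98 '{ total = prs * $4; printf "%s %.2f %.2f\n", $1, total, total / ($2 + $3) }'
}

cost_per_fix <<'EOF'
balanced 52.7 117.3 1.03
fable 55.0 110.0 1.39
opus 50.0 88.0 0.70
EOF
# balanced 100.94 0.59
# fable 136.22 0.83
# opus 68.60 0.50
```

Under that assumption, the Opus session is the cheapest per fix of these three, and the default pays about ten cents more per fix for 32 more fixes in total.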

The plain Fable session fixed about two more known bugs than the default, but Fable's model calls are retained for at least 30 days, so it isn't the default.

These runs used `dontAsk` mode. One run of the default setup in auto mode matched them. Where Claude Code runs its own classifier, the classifier added about \$0.74 a pull request; where the server does the check, it's free ([results/auto_run.json](results/auto_run.json)).
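
For a rough budget, you can add the classifier's cost to the default's. This sketch assumes the two figures add up and that your pull requests cost about what ours did; `estimate_cost` and its `local` and `server` labels are hypothetical.

```bash
# Hypothetical helper: estimate_cost PULL_REQUESTS local|server
# Assumption: 1.03 (the default setup) and 0.74 (the classifier) add up per pull request.
estimate_cost() {
  extra=0
  if [ "$2" = local ]; then extra=0.74; fi   # Claude Code runs its own classifier
  LC_ALL=C awk -v n="$1" -v extra="$extra" 'BEGIN { printf "%.2f\n", n * (1.03 + extra) }'
}

estimate_cost 100 server   # prints 103.00
estimate_cost 100 local    # prints 177.00
```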

## Setup

You need Linux (on a Mac, a Linux virtual machine or container), Python 3.11 or later, git and an Anthropic API key.

```bash
git clone https://github.com/anthropics/claude-quickstarts.git
cd claude-quickstarts/pr-review-crew
python3 -m venv .venv && source .venv/bin/activate
pip install -r requirements.txt
python -m playwright install --with-deps chromium   # the demo's page tests need it
echo "ANTHROPIC_API_KEY=your-key" > .env
```

Install `bubblewrap` from your package manager. Every command an agent runs, and every test our code runs, runs inside its sandbox, with no network and no key. On a Mac, use a Linux virtual machine, or a container where bubblewrap can create user namespaces (Docker's default profile blocks them). To run on Claude Managed Agents instead (`CREW_RUNTIME=managed`), also install `ripgrep`, which its search tools use.
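
Before a paid run, it can help to check that the tools are installed and that bubblewrap can create a user namespace. This is a minimal sketch: both helper names are hypothetical, and the `bwrap` flags are a simple smoke test, not necessarily the ones `sandbox.py` uses.

```bash
# Hypothetical helper: print each named command that isn't on PATH.
missing_tools() {
  for tool in "$@"; do
    command -v "$tool" >/dev/null 2>&1 || echo "$tool"
  done
}

# Hypothetical helper: run `true` in new user and network namespaces with a read-only root.
# Assumption: if this works, the crew's own sandbox can likely start too.
can_sandbox() {
  bwrap --ro-bind / / --unshare-user --unshare-net true 2>/dev/null
}

missing_tools git bwrap rg   # rg (ripgrep) matters only for CREW_RUNTIME=managed
if can_sandbox; then echo "sandbox works"; else echo "sandbox blocked or missing"; fi
```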

## Run the demo

The demo is a small shop, `tinyshop/`, and a pull request that adds a button to quote postage. The change has a bug that none of its own tests catch.

```bash
python demo.py
```

It builds a copy of the shop with the pull request, runs the crew on it and prints the comment the crew would post. In our test setup, it took about 14 minutes and cost \$0.68, plus \$0.40 for Claude Code's own classifier. Its comment opened like this:

```text
**Risk: medium.** If it is wrong, one feature breaks. The classifier: `tinyshop/static/app.js and index.html add a postage quote form that only displays a server-returned quote via textContent, so the worst case is a wrong or missing quote on the order screen.`.
**People:** one person other than the author approves it. Observe mode: this is what the crew would ask for, and it asked no one.
**Review crew:** 5 findings: 4 proven by a failing test, 3 fixed, 2 set aside (every fix together: `fixes/together.patch`).
- **B1** `tinyshop/static/app.js` line 171: `Ticking Fragile or Keep cold sends flags as a comma string; API iterates characters and refuses with "unknown handling flag 'f'"`
  - Proof: `tests/test_crew_b1.py` fails on the new code, and a control test beside it passes.
```

The demo names the folder it wrote to. That folder also holds `report.json`, which lists every finding and why it stood or fell. To see how the crew reviews a second push to the same pull request, run `python demo.py --later FOLDER` with that folder. Both commands take `--setup`, with a setup such as `cheap` or `thorough`.
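
A small sketch of that follow-up, assuming you run it from this folder: read the first run's report, then review the second push. The `second_push` name is hypothetical, and `json.tool` only pretty-prints the file, so it assumes nothing about the report's fields.

```bash
# Hypothetical helper: second_push FOLDER [extra demo.py options]
second_push() {
  folder=$1
  shift
  python -m json.tool "$folder/report.json" || return 1   # stop if the report is missing or invalid
  python demo.py --later "$folder" "$@"
}

# Usage, with the folder the first run named:
#   second_push FOLDER --setup cheap
```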

## Run it on your repository

Put a `crew.toml` on your default branch. It says how to run your tests, which files no fix may edit and where your project's rules live. Every key is optional, and `tinyshop/crew.toml` is an example. Then, from your repository's root:

```bash
python /path/to/pipeline.py --repo . --base origin/main --head HEAD
```

The comment and `report.json` go to `../crew-out`.

The crew runs tests with pytest only. It reads its settings from the base branch, so a pull request can't change the rules it's judged by. `--setup` picks one of six setups, such as `cheap` or `thorough`, and [GUIDE.md](GUIDE.md) says when to pick each.
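
You can check the base-branch rule with plain git. This is a sketch, assuming `crew.toml` sits at your repository's root; both helper names are hypothetical, and this isn't necessarily how `repo.py` reads the file.

```bash
# Hypothetical helper: print crew.toml as it is on the base branch.
# Assumption: crew.toml is at the repository's root.
base_settings() {
  git show "$1:crew.toml"
}

# Hypothetical helper: succeed if HEAD_REF changed crew.toml since it forked from BASE_REF.
edits_settings() {
  [ -n "$(git diff --name-only "$1...$2" -- crew.toml)" ]
}

# Usage, from your repository's root:
#   base_settings origin/main
#   edits_settings origin/main HEAD && echo "this pull request edits crew.toml"
```

An edit that the second helper reports takes effect only once it's on the base branch.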

The crew never merges and never pushes to the author's branch. Commands can still read files your user can read, so run it on a machine or CI runner with no secrets in files.
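
A quick look for readable secret files might go like this. It's a sketch that matches on file names only: the helper is hypothetical and the list of names is an assumption, so an empty result doesn't prove the machine is clean.

```bash
# Hypothetical helper: list readable files under DIR whose names often mean secrets.
# Assumption: this list of names is a starting point, not a complete one.
find_secret_files() {
  find "$1" -type f \
    \( -name '.env' -o -name '.netrc' -o -name '*.pem' \
       -o -name 'id_rsa' -o -name 'id_ed25519' -o -name 'credentials' \) \
    -exec test -r {} \; -print 2>/dev/null
}

# Usage:
#   find_secret_files "$HOME"
```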

The crew runs in auto mode. Where Claude Code checks commands with its own classifier instead of on the server, those requests are billed. They count toward the cost shown in the comment and toward the caps, so a step can reach its limit sooner. If a gateway or proxy between the crew and the API drops auto mode's check, Claude Code can refuse the commands that need it, and the crew then reports the run as not finished. Have the gateway or proxy [pass the check through](https://code.claude.com/docs/en/auto-mode-classifier-billing#make-the-session-eligible), or set `CREW_PERMISSION_MODE=dontAsk`.
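
For the second option, one way is to set the variable for a single run. This sketch assumes the crew reads `CREW_PERMISSION_MODE` from its environment; the wrapper's name is hypothetical.

```bash
# Hypothetical wrapper: run_dont_ask PATH_TO_PIPELINE [extra options]
# Assumption: pipeline.py reads CREW_PERMISSION_MODE from the environment.
run_dont_ask() {
  pipeline=$1
  shift
  CREW_PERMISSION_MODE=dontAsk python "$pipeline" --repo . --base origin/main --head HEAD "$@"
}

# Usage, from your repository's root:
#   run_dont_ask /path/to/pipeline.py --setup cheap
```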

## Run it in CI

`ci/review.yml` runs the crew on each pull request that's ready for review. Put it in `.github/workflows/`. Copy this folder, without `tinyshop/` and `tests/`, to `tools/pr-crew/` on your default branch, and store your key as the secret `ANTHROPIC_API_KEY`. Anyone who can push a branch can edit the workflow in their own pull request, so keep the key in an environment with required reviewers, or use a key with a low spend limit. [ci/README.md](ci/README.md) says what your repository must set. Start in observe mode, and read every comment before you turn on the crew's fixes.
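
The copying can be sketched as one function. The `install_crew` name is hypothetical, and it assumes the crew needs no dotfiles from this folder, since `*` skips them.

```bash
# Hypothetical helper: install_crew CREW_DIR REPO_DIR
install_crew() {
  mkdir -p "$2/.github/workflows" "$2/tools/pr-crew"
  cp "$1/ci/review.yml" "$2/.github/workflows/"
  # Assumption: no dotfile is needed. `*` skips them, so .env and .venv stay behind.
  for item in "$1"/*; do
    case "${item##*/}" in
      tinyshop|tests) ;;                       # left out of the copy
      *) cp -R "$item" "$2/tools/pr-crew/" ;;
    esac
  done
}

# Usage, from this folder:
#   install_crew . /path/to/your/repo
```

Skipping dotfiles keeps the key in `.env` out of your repository. Commit the result to your default branch.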

## Claude Managed Agents

`CREW_RUNTIME=managed` runs the same crew with the model loop on Claude Managed Agents. It's an adapter: every tool still runs in your own job, so it needs the same setup as the default. To build the crew natively on Managed Agents, with each step's tools in the cloud sandbox, read the [Managed Agents notebook](https://github.com/anthropics/claude-cookbooks/blob/main/managed_agents/CMA_review_pull_requests.ipynb).
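
A minimal way to try the adapter is on the demo, checking for `ripgrep` first. This sketch assumes `demo.py` reads `CREW_RUNTIME` from its environment; the wrapper's name is hypothetical.

```bash
# Hypothetical wrapper: run the demo on Managed Agents, passing any options through.
# Assumption: demo.py reads CREW_RUNTIME from the environment.
run_managed_demo() {
  if ! command -v rg >/dev/null 2>&1; then
    echo "install ripgrep first: the search tools use it" >&2
    return 1
  fi
  CREW_RUNTIME=managed python demo.py "$@"
}

# Usage, from this folder:
#   run_managed_demo --setup cheap
```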

## Files

- `pipeline.py`: the crew's steps, their setups and the command line.
- `repo.py`: the pull request, its copies, diff and settings, and what each agent reads.
- `sandbox.py`: the jail for every command, the hook on every tool call, and each step's limits.
- `checks.py`: what our code runs: each proof, each fix and all the fixes together.
- `triage.py`: the risk tier and how many people approve.
- `report.py`, `land.py`, `earlier.py`: the comment and `report.json`, how fixes go out, and what a later push carries over.
- `solo.py`: the one-session setup.
- `managed.py`, `managed_tools.py`: the Managed Agents adapter.
- `tables.py` and `results/`: the measured tables. `python tables.py` prints them.
- `prompts/`: each agent's prompt.
- `ci/`: the workflow and the code it runs on GitHub.
- `demo.py` and `tinyshop/`: the demo and its shop, with its pull requests.
- `tests/`: offline tests, with no model call.
- `GUIDE.md` and `images/`: the full walkthrough.

## Notebooks

- [Unblocking Code Review with the Claude Agent SDK](https://github.com/anthropics/claude-cookbooks/blob/main/claude_agent_sdk/pr_review_crew/pr_review_crew.ipynb): find, prove and fix on the demo pull request.
- [Unblocking Code Review with Claude Managed Agents](https://github.com/anthropics/claude-cookbooks/blob/main/managed_agents/CMA_review_pull_requests.ipynb): the same steps, built natively on Managed Agents.
